# Pre-flight checklist

Work through this for every entry before opening a pull request. The pull request template carries a short version; this is the full list. If any item is not a clear yes, stop and ask.

- [ ] The entry is built on, or has been re-run on, publicly available models only. No unreleased models or features are used or mentioned.
- [ ] No internal codenames, go-links, internal hostnames or URLs, Slack links, or links to employee-only documents appear anywhere in the entry (code, comments, prompts, screenshots, transcripts).
- [ ] The entry contains no customer data, internal metrics, internal benchmarks or evaluation results.
- [ ] The entry contains no secrets, tokens, API keys, credentials or internal email addresses. CI runs a secret scan, but check by hand anyway, including screenshots and transcripts.
- [ ] The entry's own name and folder name contain no Anthropic trademark (such as "Claude") and no third-party trademark or product name. The fixed parent directories, such as `claude-code/` or the model folder under `launch-demos/`, do not count.
- [ ] The Dependencies table in the entry README (see `_template/README.md`) is filled in for every runtime and build dependency, or says "None", and every license in it is permissive (MIT, Apache-2.0, BSD, ISC or similar). Anything else (GPL, AGPL, non-commercial, custom terms, unclear) is flagged in the pull request for review.
- [ ] Third-party names, logos, assets, datasets and trademarks are used only with permission or in a clearly nominative way (to identify the product, without implying endorsement), and every third-party product named in the entry has its own line in the README's Third-party notices section (see `_template/README.md`). Assets are ours or openly licensed, with attribution where required.
- [ ] Every code file in the entry carries a `Copyright <year> Anthropic PBC` line and an `SPDX-License-Identifier: Apache-2.0` line at the top (after any shebang line), in that file type's comment syntax. Formats with no comment syntax, such as JSON, are exempt.
- [ ] The entry runs from a clean checkout by following its README with placeholder configuration only. Required environment variables are documented in a `.env.example`, and no real `.env` is included in the entry.
- [ ] If a transcript is published, it has been read end to end and checked for all of the above.
- [ ] The entry's README follows `_template/README.md`, names the public model used and explains how it was built.
- [ ] The private repository's pre-flight scan passes locally.
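
The two licensing items (file headers and dependency licenses) are mechanical enough to spot-check with a short script. This is a minimal sketch, not the private repository's pre-flight scan. The function names, the extension-to-comment map, the five-line window for "at the top", the four-digit year, and reading "BSD" as the two- and three-clause SPDX identifiers are all assumptions. The file names, dependency names and year in the example are hypothetical.

```python
import re
from pathlib import PurePath

# Assumption: the year is written as four digits.
COPYRIGHT = re.compile(r"Copyright \d{4} Anthropic PBC")
SPDX = re.compile(r"SPDX-License-Identifier: Apache-2\.0")

# Assumption: a partial map of line-comment prefixes; extend it per entry.
COMMENT_PREFIX = {".py": "#", ".sh": "#", ".js": "//", ".ts": "//"}
EXEMPT = {".json"}  # formats with no comment syntax

# Assumption: "BSD" is read as these two SPDX identifiers.
PERMISSIVE = {"MIT", "Apache-2.0", "BSD-2-Clause", "BSD-3-Clause", "ISC"}


def missing_headers(name: str, text: str, window: int = 5) -> list[str]:
    """Hypothetical helper: list the header lines a file is missing."""
    suffix = PurePath(name).suffix.lower()
    if suffix in EXEMPT:
        return []
    prefix = COMMENT_PREFIX.get(suffix)
    if prefix is None:
        return ["unknown file type"]  # needs a manual check
    lines = text.splitlines()
    if lines and lines[0].startswith("#!"):
        lines = lines[1:]  # the header goes after any shebang line
    # Only comment lines within the first `window` lines count as the header.
    head = [ln for ln in lines[:window] if ln.lstrip().startswith(prefix)]
    missing = []
    if not any(COPYRIGHT.search(ln) for ln in head):
        missing.append("Copyright")
    if not any(SPDX.search(ln) for ln in head):
        missing.append("SPDX-License-Identifier")
    return missing


def licenses_to_flag(deps: dict[str, str]) -> list[str]:
    """Hypothetical helper: dependencies whose license is not on the allowlist."""
    return sorted(name for name, lic in deps.items() if lic not in PERMISSIVE)


# Hypothetical inputs.
script = (
    "#!/usr/bin/env python3\n"
    "# Copyright 2025 Anthropic PBC\n"
    "# SPDX-License-Identifier: Apache-2.0\n"
)
print(missing_headers("run.py", script))  # []
print(licenses_to_flag({"dep-a": "MIT", "dep-b": "GPL-3.0-only"}))  # ['dep-b']
```

An allowlist suits the dependency rule because anything unrecognized, including an unclear or blank license, gets flagged for review. Whether a license counts as "similar" to the permissive ones stays a reviewer's call.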

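The environment-variable item can be sketched as a check over the entry's tracked files (for example, the output of `git ls-files`) and the text of its `.env.example`. This is an illustration under stated assumptions: the helper name and variable names are hypothetical, `.env.example` is assumed to use plain `NAME=value` lines, and treating variants such as `.env.local` as real env files goes beyond what the checklist states.

```python
from pathlib import PurePosixPath


def env_problems(tracked: list[str], example: str, required: set[str]) -> list[str]:
    """Hypothetical helper: report tracked env files and undocumented variables."""
    problems = []
    for path in tracked:
        name = PurePosixPath(path).name
        # Assumption: any `.env.*` other than `.env.example` is a real env file.
        if name == ".env" or (name.startswith(".env.") and name != ".env.example"):
            problems.append(f"env file tracked: {path}")
    documented = set()
    for line in example.splitlines():
        line = line.strip()
        # Assumption: NAME=value lines; blank lines and comments are skipped.
        if line and not line.startswith("#") and "=" in line:
            documented.add(line.split("=", 1)[0].strip())
    for var in sorted(required - documented):
        problems.append(f"not in .env.example: {var}")
    return problems


# Hypothetical inputs: the variable names are placeholders.
found = env_problems(
    tracked=["README.md", ".env.example", ".env"],
    example="# placeholder values only\nEXAMPLE_API_KEY=your-key-here\n",
    required={"EXAMPLE_API_KEY", "EXAMPLE_REGION"},
)
print(found)  # ['env file tracked: .env', 'not in .env.example: EXAMPLE_REGION']
```

The sketch compares variable names only. It cannot tell a placeholder value from a real credential, so the values in `.env.example` still need to be read.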