# <Entry name>

<!-- Copy this file into your entry's folder as README.md, fill in every section, and delete the comments. Work through PREFLIGHT.md before opening a pull request. -->

One or two sentences: what this is and why we are sharing it.

## What this shows

What a reader should take away. Be specific about the capability, pattern or setup being demonstrated.

## Demo

A screenshot, GIF or short video, or a link to one. Keep binary assets small; link out for anything large.

## How it was built

- **Model:** the publicly available model(s) used, by public name. Anything built before a model's public launch must be re-run on the public model before it lands here.
- **Prompt(s):** the exact prompt(s), inline or in a `prompts/` folder.
- **Transcript:** a link to the session transcript if it can be shared; otherwise, say why not.
- **Iterations:** what you tried, what did not work, and what you changed. This is the most useful part; do not skip it.

## Run it

**Requirements:** accounts, environment variables (with a `.env.example` if there are any) and anything else needed that is not in the Dependencies table below.
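
If the entry uses environment variables, a small startup check can tell readers which ones they still need to set. This is a minimal sketch, assuming one `NAME=value` pair per line in `.env.example` and that every listed variable is required. The function name `missing_env_vars` and both variable names are hypothetical; adapt the block to your entry or delete it.

```python
import os

# Hypothetical .env.example contents: placeholder names, never real secrets.
ENV_EXAMPLE = """\
# Key for the external service this entry calls
EXAMPLE_API_KEY=
EXAMPLE_OUTPUT_DIR=./out
"""


def missing_env_vars(example_text, environ):
    """Return the names in example_text that are unset or empty in environ.

    Hypothetical helper. Assumes one NAME=value pair per line and treats
    every listed name as required, even if it has an example value.
    """
    missing = []
    for raw_line in example_text.splitlines():
        line = raw_line.strip()
        # Skip blank lines, comments and anything that is not an assignment.
        if not line or line.startswith("#") or "=" not in line:
            continue
        name = line.split("=", 1)[0].strip()
        if not environ.get(name):
            missing.append(name)
    return missing


if __name__ == "__main__":
    # Report only variable names, so no values end up in logs.
    for name in missing_env_vars(ENV_EXAMPLE, os.environ):
        print(f"Missing environment variable: {name}")
```

Reading the names from `.env.example` itself, rather than from the inline string used here, keeps the check and the documented requirements from drifting apart.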

**Steps:**

1. ...
2. ...

## Notes / limitations

Known rough edges, things that are hard-coded, what you would do differently, and anything a reader should not rely on.

## Dependencies

<!-- One row per runtime or build dependency. Use the SPDX identifier for the license (MIT, Apache-2.0, BSD-3-Clause, ISC, ...). In the pull request, flag any license that is not permissive. Write "None" if the entry has no dependencies. -->

| Name | Version | License (SPDX) | Source |
| --- | --- | --- | --- |
| ... | ... | ... | ... |

## Third-party notices

<!-- One line per third-party product, service or mark named in this entry. If there are none, replace the section body with "None". -->

[Product] is a trademark of [Owner]; use here is descriptive and implies no endorsement.

---

Shared as-is as part of claude-code-playground. Not an official Anthropic product; no support or maintenance is implied. See the root README and LICENSE.
